---
title: Link a cloud account
url: https://platform.claude.com/docs/en/manage-claude/linked-cloud-accounts/setup
description: Identify an AWS account, Google Cloud project, or Azure subscription in the Verification Portal, grant verification access in your cloud, and verify.
---

To link an account, you work in the Verification Portal while an admin of the cloud account runs a short setup in your cloud. The result is a [linked cloud account](https://platform.claude.com/docs/en/manage-claude/linked-cloud-accounts), which you can’t unlink yourself.

Don’t use these steps in either of these cases:

* If your own customers use Claude through your product on Claude in Microsoft Foundry, don’t link the Azure subscription yourself. Your Anthropic account team links your Foundry organization instead. For what to send them, see [If you use Microsoft Foundry](https://platform.claude.com/docs/en/manage-claude/user-profiles/platforms#microsoft-foundry) in Use user profiles on a cloud platform.
* To get Enterprise Frontier Safeguards (EFS) or zero data retention (ZDR) on Amazon Bedrock, start the link from AWS. For EFS, follow [Enterprise Frontier Safeguards on Amazon Bedrock](https://platform.claude.com/docs/en/manage-claude/enterprise-frontier-safeguards/setup-amazon-bedrock). For ZDR for your end customers, follow [Set up ZDR for your end customers](https://platform.claude.com/docs/en/manage-claude/user-profiles/offer-zero-data-retention?cloud=aws_bedrock#set-up-zdr). For ZDR for your company’s own use, ask your account team how to start.
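
The two exceptions above can be written as a small routing function. This is a minimal sketch, and the function name, parameter names, and string keys are all hypothetical:

```python
from typing import Optional

# Hypothetical keys for the three Amazon Bedrock goals that start from AWS.
BEDROCK_STARTING_POINTS = {
    "efs": "Enterprise Frontier Safeguards on Amazon Bedrock",
    "zdr_end_customers": "Set up ZDR for your end customers",
    "zdr_own_use": "Ask your account team how to start",
}


def where_to_start(
    cloud: str,
    *,
    customers_on_foundry: bool = False,
    bedrock_goal: Optional[str] = None,
) -> str:
    """Return where the link should start (hypothetical helper)."""
    # Exception 1: your customers use Claude through your product on Foundry.
    if cloud == "azure" and customers_on_foundry:
        return "Your account team links your Foundry organization"
    # Exception 2: EFS or ZDR on Amazon Bedrock.
    if cloud == "aws" and bedrock_goal is not None:
        return BEDROCK_STARTING_POINTS[bedrock_goal]
    # Neither exception applies.
    return "Follow the steps on this page"


print(where_to_start("aws", bedrock_goal="efs"))
```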

## Before you begin

You need the following:

* **A role that can link accounts:** Admin in the Claude Console, or Owner or Primary Owner on a Claude Team or Claude Enterprise plan. You need it in every organization that’s linked to yours in the portal.
* **An admin of the cloud account:** An AWS account admin, a Google Cloud project owner, or an Azure directory admin and subscription owner.
* **Separate accounts, if you use Claude both internally and for customers:** Keep internal use and customer use in separate accounts.
* **For Azure, a Claude model:** It must already be [deployed in Microsoft Foundry](https://learn.microsoft.com/en-us/azure/foundry/foundry-models/how-to/use-foundry-models-claude) in the subscription.
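
One way to check the Azure requirement is to list the deployments on your Foundry resource and look for a Claude model. This sketch assumes that the Azure CLI lists your Foundry deployments under `az cognitiveservices account deployment list` and that Claude model names start with `claude`. The helper names and uppercase placeholders are hypothetical:

```python
import json
import shlex


def list_deployments_command(
    subscription_id: str, resource_group: str, resource_name: str
) -> list[str]:
    """Build a read-only Azure CLI command (hypothetical helper)."""
    return [
        "az", "cognitiveservices", "account", "deployment", "list",
        "--subscription", subscription_id,
        "--resource-group", resource_group,
        "--name", resource_name,
        "--output", "json",
    ]


def claude_deployments(cli_output: str) -> list[str]:
    """Return the names of deployments whose model looks like Claude."""
    # Assumption: each entry has properties.model.name, and Claude model
    # names start with "claude".
    return [
        deployment["name"]
        for deployment in json.loads(cli_output)
        if deployment["properties"]["model"]["name"].lower().startswith("claude")
    ]


# Print the command with placeholder values, ready to edit and run.
print(shlex.join(
    list_deployments_command("SUBSCRIPTION_ID", "RESOURCE_GROUP", "RESOURCE_NAME")
))
```

Run the printed command and pass its output to `claude_deployments`. An empty list suggests that this resource has no Claude deployment yet.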

## 1. Check for reasons to wait

Contact your account team before you link in any of these cases:

* The account already has ZDR or a data retention exemption.
* You offer end customers ZDR. Plan how to [separate eligible traffic](https://platform.claude.com/docs/en/manage-claude/user-profiles/check-eligibility#separate-eligible-traffic) before you link anything.
* Another of your Anthropic organizations uses the account, such as the one behind Claude Models on Google Cloud (Anthropic managed) or Claude Platform on AWS.
* You want to link an AWS GovCloud (US) account or its associated standard account.
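
If you plan to link several accounts, you can run this list as a checklist for each one. This is a minimal sketch in which you fill in the facts yourself, and the class, field, and function names are hypothetical:

```python
from dataclasses import dataclass


@dataclass
class AccountFacts:
    """What you know about one cloud account (hypothetical fields)."""

    has_zdr_or_retention_exemption: bool = False
    offers_end_customers_zdr: bool = False
    used_by_another_anthropic_org: bool = False
    govcloud_or_associated_account: bool = False


def reasons_to_wait(facts: AccountFacts) -> list[str]:
    """Return every reason to contact your account team before linking."""
    checks = [
        (facts.has_zdr_or_retention_exemption, "ZDR or retention exemption"),
        (facts.offers_end_customers_zdr, "offers end customers ZDR"),
        (facts.used_by_another_anthropic_org, "used by another organization"),
        (facts.govcloud_or_associated_account, "GovCloud or associated account"),
    ]
    # Any single match is enough to wait, so keep all of them for the request.
    return [reason for applies, reason in checks if applies]


print(reasons_to_wait(AccountFacts(offers_end_customers_zdr=True)))
```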

If you offer EFS to your customers, don’t open the portal from your internal organization yet, and don’t switch to it in the portal. Until that organization is linked to the one that serves your customers, either action can block the link. For the order to follow, see [Get Enterprise Frontier Safeguards for your internal organization](https://platform.claude.com/docs/en/manage-claude/enterprise-frontier-safeguards/platforms-internal-organization).

## 2. Open the portal in the right organization

<Warning>
  Check which organization you’re signed in to, because you can’t move the account to another one yourself.
</Warning>

Sign in to the [Verification Portal](https://portal.anthropic.com). If you sign in to the Claude Console through AWS or Google Cloud, click **Open Verification Portal** on the Console’s [Grants or Programs](https://platform.claude.com/settings/grants) page instead. If your company has no Anthropic organization, create a free account in the portal and select **Company or organization**.

The current organization’s name is at the bottom of the portal’s sidebar, and you can click it to select another. Which organization to link from depends on why you link:

* **For a program:** The organization that has the program or is applying for it
* **To send user profile IDs:** The organization that creates your user profiles, as [Use user profiles on a cloud platform](https://platform.claude.com/docs/en/manage-claude/user-profiles/platforms) explains
* **For both, from two organizations:** Ask your account team which to use
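
These three cases reduce to one rule: link from the organization that matches your reason, and stop if your reasons point to two different organizations. This is a minimal sketch with hypothetical function, parameter, and organization names:

```python
from typing import Optional


def organization_to_link_from(
    program_org: Optional[str] = None,
    profile_org: Optional[str] = None,
) -> Optional[str]:
    """Return the organization to link from, or None to ask your account team.

    program_org: the organization that has or is applying for the program.
    profile_org: the organization that creates your user profiles.
    (Hypothetical helper; pass only the reasons that apply to you.)
    """
    candidates = {org for org in (program_org, profile_org) if org}
    if not candidates:
        raise ValueError("give at least one reason to link")
    if len(candidates) > 1:
        # Both reasons, two organizations: the account team decides.
        return None
    return candidates.pop()


print(organization_to_link_from(program_org="Example Org"))
```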

## 3. Enter the account’s ID

Open [your linked accounts](https://portal.anthropic.com/linked-accounts) and click **Link account**. Select your cloud, enter the account’s ID, and click **Next**:

* **AWS:** The 12-digit account ID. Then, answer **Which kind of AWS account is this?**
* **Google Cloud:** The project ID, not the project number.
* **Microsoft Azure:** The subscription ID and the directory (tenant) ID.

The portal shows the setup for that account.
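
If you don’t have the IDs at hand, each cloud’s CLI can print them. This sketch lists those commands and checks the shape of an ID before you paste it, which catches a project number entered in place of a project ID. It assumes that each CLI is signed in to the account that you want to link. The patterns are rough local checks, not the portal’s own validation, and the names are hypothetical:

```python
import re
import shlex

# Read-only commands that print the IDs for the signed-in account.
LOOKUP_COMMANDS = {
    "aws": ["aws", "sts", "get-caller-identity",
            "--query", "Account", "--output", "text"],
    "gcp": ["gcloud", "config", "get-value", "project"],
    "azure": ["az", "account", "show",
              "--query", "{subscriptionId:id, tenantId:tenantId}",
              "--output", "json"],
}

# Assumption: rough format checks only, not the portal's validation rules.
ID_PATTERNS = {
    # 12 digits, no hyphens.
    "aws": r"[0-9]{12}",
    # 6 to 30 characters that start with a letter, so a project number fails.
    "gcp": r"[a-z][a-z0-9-]{4,28}[a-z0-9]",
    # Subscription and directory (tenant) IDs are both GUIDs.
    "azure": r"[0-9a-fA-F]{8}(-[0-9a-fA-F]{4}){3}-[0-9a-fA-F]{12}",
}


def looks_valid(cloud: str, value: str) -> bool:
    """Return True if value has the expected shape (hypothetical helper)."""
    return re.fullmatch(ID_PATTERNS[cloud], value.strip()) is not None


for cloud, command in LOOKUP_COMMANDS.items():
    print(f"{cloud}: {shlex.join(command)}")
```

A passing check means only that the format looks right. Confirm that the ID belongs to the account you mean to link.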

## 4. Grant verification access

In the account that you entered, run the setup exactly as the portal shows it, because verification checks for that specific setup. The setup gives Anthropic this access:

* **AWS:** A role named `AnthropicVerification`, whose only permission is to read its own definition
* **Google Cloud:** Read-only access to the project’s basic details and its IAM policy
* **Microsoft Azure:** The Reader role on the subscription, which can view its resources and settings, and some data such as logs

If your cloud admin is someone else, send them the commands. For AWS, click **Or use the AWS CLI** to see them. For Azure, also send the directory (tenant) ID. Someone with a Microsoft Entra role such as Cloud Application Administrator runs the first command, and a subscription owner runs the second.
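
To review what the setup granted, the admin can run read-only commands in the account. This sketch builds those commands. It doesn’t replace the portal’s setup or reproduce the checks that verification runs. The function name and uppercase placeholders are hypothetical:

```python
import shlex

ROLE_NAME = "AnthropicVerification"


def review_commands(cloud: str, account_id: str) -> list[list[str]]:
    """Build read-only commands that show the granted access (hypothetical helper)."""
    if cloud == "aws":
        # The AWS CLI uses the signed-in account, so account_id isn't needed.
        # Show the role, then the names of its inline and attached policies.
        return [
            ["aws", "iam", "get-role", "--role-name", ROLE_NAME],
            ["aws", "iam", "list-role-policies", "--role-name", ROLE_NAME],
            ["aws", "iam", "list-attached-role-policies", "--role-name", ROLE_NAME],
        ]
    if cloud == "gcp":
        # Show every role binding on the project.
        return [["gcloud", "projects", "get-iam-policy", account_id, "--format=json"]]
    if cloud == "azure":
        # Show who has the Reader role at subscription scope.
        return [[
            "az", "role", "assignment", "list",
            "--role", "Reader",
            "--scope", f"/subscriptions/{account_id}",
            "--output", "table",
        ]]
    raise ValueError(f"unknown cloud: {cloud}")


for command in review_commands("azure", "SUBSCRIPTION_ID"):
    print(shlex.join(command))
```

Compare the output with the setup that the portal shows.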

When the setup finishes, click **I’ve granted access**. From then on, the portal saves the attempt, but only in the browser that you’re using.

## 5. Say what the account is used for

For an AWS account or a Google Cloud project, the portal might ask what the account is used for. Answer carefully, because some access levels work only with **Internal use**, and you need Anthropic support to change the answer later. The options are:

* **Internal use:** Assistants, coding help, or data analysis for you or your team
* **Customer use:** A product or service that people outside your business use, even if it’s free or your end users can’t prompt the model
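
The deciding question is who uses the product, not whether it’s free or whether end users can prompt the model. This minimal sketch applies that reading to the workloads in one account and flags a mix, because internal use and customer use belong in separate accounts. The class, field, and function names are hypothetical:

```python
from dataclasses import dataclass


@dataclass
class Workload:
    """One use of Claude in the account (hypothetical fields)."""

    name: str
    used_outside_business: bool
    is_free: bool = False
    end_users_can_prompt: bool = True


def account_use(workloads: list[Workload]) -> str:
    """Return the answer that fits every workload in the account."""
    # is_free and end_users_can_prompt don't change the answer.
    uses = {
        "Customer use" if w.used_outside_business else "Internal use"
        for w in workloads
    }
    if not uses:
        raise ValueError("list at least one workload")
    if len(uses) > 1:
        raise ValueError("split internal and customer use into separate accounts")
    return uses.pop()


# A free feature that outside users can't prompt is still customer use.
summary = Workload("summaries", True, is_free=True, end_users_can_prompt=False)
print(account_use([summary]))  # Customer use
```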

## 6. Verify the link

Click **Verify**. When the portal says that the account is linked, follow any further prompts and click **Done**.

**Done** opens the account’s page, where the status is **Linked**. The portal lists a Google Cloud project by its project number, not by the project ID that you entered. For any other status or an error, find the fix in [Linked cloud accounts troubleshooting](https://platform.claude.com/docs/en/manage-claude/linked-cloud-accounts/troubleshooting).
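
To match a project number in the portal to the project ID that you entered, you can look up the number with `gcloud`. This sketch assumes that `gcloud` is installed and signed in with access to the project. The function name and the `run` parameter are hypothetical:

```python
import subprocess
from typing import Callable


def project_number(
    project_id: str,
    run: Callable[..., subprocess.CompletedProcess] = subprocess.run,
) -> str:
    """Return the project number for a project ID (hypothetical helper).

    Assumption: gcloud is on PATH and can read the project. The run
    parameter lets you substitute a stub when gcloud isn't available.
    """
    result = run(
        ["gcloud", "projects", "describe", project_id,
         "--format=value(projectNumber)"],
        capture_output=True,
        text=True,
        check=True,  # Raise CalledProcessError if gcloud fails.
    )
    # Drop the trailing newline that gcloud prints.
    return result.stdout.strip()
```

Call `project_number` with your project ID, and compare the result with the number on the account’s page.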

## After you link

Depending on why you linked, you might have one more step:

* **For the Cyber Verification Program, on an AWS account or a Google Cloud project:** [Turn on program access for the linked account](https://platform.claude.com/docs/en/manage-claude/linked-cloud-accounts#turn-on-program-access).
* **To send user profile IDs:** Tell your account team which accounts or projects you linked.

## Remove access or unlink the account

You can remove the access that you granted in step 4 at any time. The account’s page in the portal says how, under **How to revoke**. The account stays linked. For an AWS account or a Google Cloud project, you can’t [refresh the linked account](https://platform.claude.com/docs/en/manage-claude/linked-cloud-accounts#refresh-a-linked-account) until you grant the access again.

To unlink an account or move it to another organization, contact your account team or [Anthropic support](https://support.claude.com/en/articles/9015913-how-to-get-support).

## More on linked cloud accounts

<CardGroup cols={2}>
  <Card title="Linked cloud accounts" icon="link" href="https://platform.claude.com/docs/en/manage-claude/linked-cloud-accounts">
    Decide whether to link, and turn on program access
  </Card>

  <Card title="Linked cloud accounts troubleshooting" icon="wrench" href="https://platform.claude.com/docs/en/manage-claude/linked-cloud-accounts/troubleshooting">
    Match what you see in the portal to its fix
  </Card>
</CardGroup>