---
title: Linked cloud accounts troubleshooting
url: https://platform.claude.com/docs/en/manage-claude/linked-cloud-accounts/troubleshooting
description: Fix an AWS account, Google Cloud project, or Azure subscription that won't verify or link in the Verification Portal.
---

Find the message or status that you see in the Verification Portal, or in your cloud, when you [link a cloud account](https://platform.claude.com/docs/en/manage-claude/linked-cloud-accounts/setup), and follow the steps in that section.

## The portal says “Couldn’t verify access” while you link

Wait a minute, and then click **Try again**. Your cloud can take that long to apply the setup.

If verification still fails, work through the likely causes that the portal lists under the message. To see the setup again, click **Back to instructions**. If none of the portal’s causes fits, check the following for your cloud:

* **AWS:** Ask your AWS admins whether a resource control policy stops principals outside your AWS organization from assuming roles.
* **Microsoft Azure:** If someone gave Anthropic’s app the Reader role without using the Verification Portal’s commands, such as in the Azure portal, delete that role assignment. Then, have a subscription owner run the second of the Verification Portal’s two commands again.
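
The following is a minimal sketch of both checks. For AWS, it flags one common policy pattern: a `Deny` statement that covers `sts:AssumeRole` and tests `aws:PrincipalOrgID`. For Azure, it builds the CLI commands that list and delete a Reader assignment, assuming the assignment is at subscription scope and that you know the ID of Anthropic’s app. The function names are hypothetical.

```python
import fnmatch
import shlex


def as_list(value):
    # IAM policy JSON allows either a single value or a list of values.
    return value if isinstance(value, list) else [value]


def org_restricted_denies(policy: dict) -> list:
    """Hypothetical helper: find Deny statements that may block outside principals."""
    found = []
    for statement in as_list(policy.get("Statement", [])):
        if statement.get("Effect") != "Deny":
            continue
        # Actions are case-insensitive and can contain wildcards, such as "sts:*".
        actions = [a.lower() for a in as_list(statement.get("Action", []))]
        if not any(fnmatch.fnmatchcase("sts:assumerole", a) for a in actions):
            continue
        # Assumption: the policy restricts by aws:PrincipalOrgID. Other keys are missed.
        keys = {
            key.lower()
            for block in statement.get("Condition", {}).values()
            for key in block
        }
        if "aws:principalorgid" in keys:
            found.append(statement)
    return found


def azure_reader_commands(subscription_id: str, app_id: str) -> list:
    """Hypothetical helper: return the list and delete commands, without running them."""
    # Assumption: the Reader role was assigned at subscription scope.
    common = [
        "--assignee", app_id,
        "--role", "Reader",
        "--scope", f"/subscriptions/{subscription_id}",
    ]
    return [
        shlex.join(["az", "role", "assignment", verb, *common])
        for verb in ("list", "delete")
    ]
```

Your AWS admins can list the policies attached to an account with `aws organizations list-policies-for-target --target-id ACCOUNT_ID --filter RESOURCE_CONTROL_POLICY`, and should check the parent organizational units and the root as well. An empty result from the sketch doesn’t rule out a block. On Azure, review the output of the `list` command before you run `delete`.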

## The status isn’t Linked

Open the account from the **Linked accounts** page, and follow the step for its status:

| Status | What to do |
| ----- | ----- |
| **Waiting for verification** | Click **Continue verification**. The account isn’t linked yet. |
| **Verification failed** | Click **Retry verification**. The account isn’t linked yet. |
| **In progress** | Wait. The account is linked, and Anthropic is still sharing your existing user profiles with it. |
| **Taking longer than expected** | The account is linked, but sharing your existing user profiles with it has stalled. If the status doesn’t change, contact your account team or [Anthropic support](https://support.claude.com/en/articles/9015913-how-to-get-support). |

Until verification succeeds, the attempt is saved only in your browser, so other admins see the account as not linked.

## A Google Cloud command says “do not belong to a permitted customer”

Ask your Google Cloud organization admins to let this project grant a role to Anthropic’s verifier service account, which the command names. Then, run the command again. If your domain-restricted sharing policy can allow only whole organizations, ask your Anthropic account team for the ID to allow.

This error comes from a domain-restricted sharing policy, which allows IAM grants only to your organization’s members. A change to the policy can take up to 15 minutes to apply. The error can also say “not in permitted organization”.
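
As a minimal sketch, the following builds a command that shows the policy in effect on the project, and reruns the portal’s command while the policy change propagates. It assumes that your organization enforces the policy through the `iam.allowedPolicyMemberDomains` constraint (yours might use another one). The function names and the 60-second interval are hypothetical.

```python
import shlex
import subprocess
import time

# The two wordings of the domain-restricted sharing error.
POLICY_ERRORS = (
    "do not belong to a permitted customer",
    "not in permitted organization",
)


def describe_policy_command(project_id: str) -> str:
    """Hypothetical helper: return a command that prints the effective policy."""
    # Assumption: the policy is enforced through this constraint.
    constraint = "iam.allowedPolicyMemberDomains"
    return shlex.join(
        ["gcloud", "org-policies", "describe", constraint,
         f"--project={project_id}", "--effective"]
    )


def retry_while_blocked(command: str, run=subprocess.run, sleep=time.sleep,
                        interval: int = 60, limit: int = 15 * 60):
    """Hypothetical helper: rerun a command while the policy error persists."""
    waited = 0
    while True:
        # Run the command through the shell, as you would in a terminal.
        result = run(command, shell=True, capture_output=True, text=True)
        # Collapse whitespace in case the message wraps across lines.
        stderr = " ".join(result.stderr.split())
        blocked = any(error in stderr for error in POLICY_ERRORS)
        # Stop on success, on an unrelated error, or after the time limit.
        if not blocked or waited >= limit:
            return result
        sleep(interval)
        waited += interval
```

The loop stops on any other error, because waiting helps only while the policy change propagates.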

## The portal says “This account is already linked somewhere else”

Check whether another of your organizations holds the link. To move the account, contact your account team or [Anthropic support](https://support.claude.com/en/articles/9015913-how-to-get-support). An account can be linked in only one place at a time, so trying again doesn’t help.

## The portal verifies an Azure subscription but doesn’t link it

Leave the setup in Azure as it is, because access was verified. If your own customers use Claude through your product, don’t link again. Instead, contact your account team, and see [If you use Microsoft Foundry](https://platform.claude.com/docs/en/manage-claude/user-profiles/platforms#microsoft-foundry) for what to send them. Otherwise, follow the step for the message that you see:

| Message | What to do |
| ----- | ----- |
| “No Claude usage found in Microsoft Foundry for this subscription” | Check that you use Claude in this subscription. If no Claude model is deployed there, deploy one and link again. Otherwise, contact your account team. |
| “Claude usage in this subscription is already linked somewhere else” | Link the subscription once more. If you get the same message, contact your account team. |
| “This subscription couldn’t be linked” | Contact your account team, and give them the subscription ID. |
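
For the “No Claude usage found” message, this minimal sketch looks for Claude deployments in the subscription with the Azure CLI. It assumes that you’re signed in with `az login`, that your Foundry resources have the kind `AIServices`, and that Claude model names contain `claude`. The function names are hypothetical.

```python
import json
import shutil
import subprocess


def az_json(*args):
    """Hypothetical helper: run an Azure CLI command and parse its JSON output."""
    az_path = shutil.which("az") or "az"
    result = subprocess.run(
        [az_path, *args, "--output", "json"],
        capture_output=True, text=True, check=True,
    )
    return json.loads(result.stdout)


def claude_deployments(subscription_id: str, az=az_json) -> list:
    """Hypothetical helper: return (resource, deployment, model) for Claude models."""
    found = []
    accounts = az("cognitiveservices", "account", "list",
                  "--subscription", subscription_id)
    for account in accounts:
        # Assumption: Foundry resources have the kind "AIServices".
        if account.get("kind") != "AIServices":
            continue
        deployments = az(
            "cognitiveservices", "account", "deployment", "list",
            "--name", account["name"],
            "--resource-group", account["resourceGroup"],
            "--subscription", subscription_id,
        )
        for deployment in deployments:
            model_info = (deployment.get("properties") or {}).get("model") or {}
            model = model_info.get("name") or ""
            # Assumption: Claude model names contain "claude".
            if "claude" in model.lower():
                found.append((account["name"], deployment["name"], model))
    return found
```

The sketch sees only the resources that your Azure role can read, so confirm an empty result in Microsoft Foundry before you deploy a model.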

## The portal says “Account limit reached”

Contact your account team or [Anthropic support](https://support.claude.com/en/articles/9015913-how-to-get-support) to link more accounts. Your organization has already linked the maximum number of accounts for the cloud that you selected.

## The portal says “Admin access needed”

Check that you’re signed in to the organization that you want to link from. If you aren’t, [open the portal in the right organization](https://platform.claude.com/docs/en/manage-claude/linked-cloud-accounts/setup#open-the-portal). If you are, and you have a [role that can link accounts](https://platform.claude.com/docs/en/manage-claude/linked-cloud-accounts/setup#before-you-begin), click **Try again**. Otherwise, ask someone who has that role to link the account.

## The portal says “You have view-only access here”

With view-only access, the page doesn’t show you the **Link account** button. Find someone who is an admin of all the organizations that are linked to yours in the portal, and ask them to link the account, or contact [Anthropic support](https://support.claude.com/en/articles/9015913-how-to-get-support). Don’t switch to another organization to get the button, because you can’t move the link afterward.

## Refresh says “Couldn’t verify access”

When you [refresh a linked account](https://platform.claude.com/docs/en/manage-claude/linked-cloud-accounts#refresh-a-linked-account) and get this message, grant the access again:

1. On the **Linked accounts** page, click **Link account** and enter the same account. For a Google Cloud project, enter the project ID, not the number that the page lists.
2. Run the setup that the portal shows, click **I’ve granted access**, and then click **Verify**.

The access might have been removed, set up in a way that the portal no longer accepts, or never set up. The account stays linked in the meantime. If the portal says “Account limit reached” when you click **Next**, contact [Anthropic support](https://support.claude.com/en/articles/9015913-how-to-get-support) and say that the account is already linked.
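
Step 1 asks for the Google Cloud project ID, but the page lists the project number. This minimal sketch looks up the ID with the `gcloud` CLI, assuming that you’re signed in and can view the project. The function name is hypothetical.

```python
import subprocess


def project_id_from_number(project_number: str, run=subprocess.run) -> str:
    """Hypothetical helper: return the project ID for a project number."""
    if not project_number.isdigit():
        raise ValueError("Expected a numeric project number")
    # Assumption: gcloud is installed, signed in, and allowed to view the project.
    result = run(
        ["gcloud", "projects", "describe", project_number,
         "--format=value(projectId)"],
        capture_output=True, text=True, check=True,
    )
    # gcloud prints the bare value followed by a newline.
    return result.stdout.strip()
```

Enter the returned value in the portal in place of the number.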

## Refresh doesn’t link a Claude Platform organization

Follow the step for the message that you see:

| Message | What to do |
| ----- | ----- |
| “No Claude Platform organization was found for this account” | If you created the organization recently, click **Refresh** again in a few minutes. |
| “The Claude Platform organization on this account is already managed under another Verification Portal profile” | Sign in as an admin of that organization, or contact [Anthropic support](https://support.claude.com/en/articles/9015913-how-to-get-support). |

## Get more help

Contact your Anthropic account team or [Anthropic support](https://support.claude.com/en/articles/9015913-how-to-get-support). Include your organization’s name, the account’s ID, and the exact message that you got.
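
One way to gather these details is sketched here. It assumes that each cloud’s CLI is signed in to the account, project, or subscription that you’re trying to link. The function name and the layout of the text are hypothetical, not a format that support requires.

```python
import shutil
import subprocess

# Each command prints the ID that the CLI currently points at.
# Assumption: that is the account, project, or subscription you want to link.
ID_COMMANDS = {
    "AWS": ["aws", "sts", "get-caller-identity",
            "--query", "Account", "--output", "text"],
    "Google Cloud": ["gcloud", "config", "get-value", "project"],
    "Microsoft Azure": ["az", "account", "show",
                        "--query", "id", "--output", "tsv"],
}


def support_details(organization: str, cloud: str, message: str,
                    run=subprocess.run) -> str:
    """Hypothetical helper: return the details to paste into a support request."""
    program, *args = ID_COMMANDS[cloud]
    result = run(
        [shutil.which(program) or program, *args],
        capture_output=True, text=True, check=True,
    )
    return "\n".join([
        f"Organization: {organization}",
        f"{cloud} account ID: {result.stdout.strip()}",
        f"Message: {message}",
    ])
```

Check the ID against the one in the portal before you send it, because your CLI might point at a different account.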

## More on linked cloud accounts

<CardGroup cols={2}>
  <Card title="Linked cloud accounts" icon="link" href="https://platform.claude.com/docs/en/manage-claude/linked-cloud-accounts">
    Decide whether to link, and turn on program access
  </Card>

  <Card title="Link a cloud account" icon="settings" href="https://platform.claude.com/docs/en/manage-claude/linked-cloud-accounts/setup">
    Identify the account, grant verification access, and verify
  </Card>
</CardGroup>
